---
title: Model cards
url: https://platform.claude.com/docs/en/resources/overview
description: System cards and model cards with detailed documentation for Claude models.
---

<CardGroup cols={3}>
  <Card title="Claude Opus 5.6 and Sonnet 5.6 System Card" icon="file" href="https://www.anthropic.com/document/claude-opus-5-6-sonnet-5-6-system-card">
    Detailed documentation of Claude Opus 5.6 and Claude Sonnet 5.6.
  </Card>

  <Card title="Claude Fable 5.2 and Mythos 5.2 System Card" icon="file" href="https://www.anthropic.com/document/claude-fable-5-2-mythos-5-2-system-card">
    Detailed documentation of Claude Fable 5.2 and Claude Mythos 5.2.
  </Card>

  <Card title="Claude Haiku 5.5 System Card" icon="file" href="https://www.anthropic.com/document/claude-haiku-5-5-system-card">
    Detailed documentation of Claude Haiku 5.5.
  </Card>

  <Card title="Claude Sonnet 5.5 System Card" icon="file" href="https://www.anthropic.com/document/claude-sonnet-5-5-system-card">
    Detailed documentation of Claude Sonnet 5.5.
  </Card>

  <Card title="Claude Opus 5.5 System Card" icon="file" href="https://www.anthropic.com/claude-opus-5-5-system-card">
    Detailed documentation of Claude Opus 5.5.
  </Card>

  <Card title="Claude Fable 5.1 and Mythos 5.1 System Card" icon="file" href="https://www.anthropic.com/claude-fable-5-1-mythos-5-1-system-card">
    Detailed documentation of Claude Fable 5.1 and Claude Mythos 5.1.
  </Card>

  <Card title="Claude Opus 5 System Card" icon="file" href="https://www.anthropic.com/claude-opus-5-system-card">
    Detailed documentation of Claude Opus 5.
  </Card>

  <Card title="Claude Sonnet 5 System Card" icon="file" href="https://www.anthropic.com/claude-sonnet-5-system-card">
    Detailed documentation of Claude Sonnet 5.
  </Card>

  <Card title="Claude Fable 5 and Mythos 5 System Card" icon="file" href="https://www.anthropic.com/claude-fable-5-mythos-5-system-card">
    Detailed documentation of Claude Fable 5 and Claude Mythos 5.
  </Card>

  <Card title="Claude Opus 4.8 System Card" icon="file" href="https://www.anthropic.com/claude-opus-4-8-system-card">
    Detailed documentation of Claude Opus 4.8.
  </Card>

  <Card title="Claude Opus 4.7 System Card" icon="file" href="https://www.anthropic.com/claude-opus-4-7-system-card">
    Detailed documentation of Claude Opus 4.7.
  </Card>

  <Card title="Claude Mythos Preview System Card" icon="file" href="https://www.anthropic.com/claude-mythos-preview-system-card">
    Detailed documentation of Claude Mythos Preview.
  </Card>

  <Card title="Claude Sonnet 4.6 System Card" icon="file" href="https://www.anthropic.com/claude-sonnet-4-6-system-card">
    Detailed documentation of Claude Sonnet 4.6.
  </Card>

  <Card title="Claude Opus 4.6 System Card" icon="file" href="https://www.anthropic.com/claude-opus-4-6-system-card">
    Detailed documentation of Claude Opus 4.6.
  </Card>

  <Card title="Claude Opus 4.5 System Card" icon="file" href="https://www.anthropic.com/claude-opus-4-5-system-card">
    Detailed documentation of Claude Opus 4.5.
  </Card>

  <Card title="Claude Haiku 4.5 System Card" icon="file" href="https://www.anthropic.com/claude-haiku-4-5-system-card">
    Detailed documentation of Claude Haiku 4.5.
  </Card>

  <Card title="Claude Sonnet 4.5 System Card" icon="file" href="https://www.anthropic.com/claude-sonnet-4-5-system-card">
    Detailed documentation of Claude Sonnet 4.5.
  </Card>

  <Card title="Claude Opus 4.1 System Card" icon="file" href="https://www.anthropic.com/claude-opus-4-1-system-card">
    Detailed documentation of Claude Opus 4.1.
  </Card>

  <Card title="Claude 4 System Card" icon="file" href="https://www.anthropic.com/claude-4-system-card">
    Detailed documentation of Claude 4 models.
  </Card>

  <Card title="Claude Sonnet 3.7 System Card" icon="file" href="https://www.anthropic.com/claude-3-7-sonnet-system-card">
    Detailed documentation of Claude Sonnet 3.7, including performance and safety details.
  </Card>

  <Card title="Claude Haiku 3.5 and Sonnet 3.5 System Card" icon="file" href="https://www-cdn.anthropic.com/c7822cdc35ad788ec87e14b3a9d45010f1f86c38.pdf">
    Detailed documentation of Claude Haiku 3.5 and Claude Sonnet 3.5.
  </Card>

  <Card title="Claude 3 Model Card" icon="file" href="https://www.anthropic.com/claude-3-model-card">
    Detailed documentation of Claude 3 models, including the latest Claude 3.5 addendum.
  </Card>

  <Card title="Claude 2 Model Card" icon="file" href="https://www.anthropic.com/claude-2-model-card">
    Detailed documentation of Claude 2 models.
  </Card>
</CardGroup>